# Changelog

## [0.2.4](https://github.com/anthropics/ClaudeForFoundationModels/compare/0.2.3...0.2.4) (2026-12-21)


### Features

* **models:** add Opus 5.6, Sonnet 5.6 and Fable 5.2 ([#47](https://github.com/anthropics/ClaudeForFoundationModels/issues/47)) ([71bb603](https://github.com/anthropics/ClaudeForFoundationModels/commit/71bb603ba5d87bc3c6b6db0d204008a242149256))

## [0.2.3](https://github.com/anthropics/ClaudeForFoundationModels/compare/0.2.2...0.2.3) (2026-10-07)


### Features

* **models:** add claude-haiku-5-5 ([#40](https://github.com/anthropics/ClaudeForFoundationModels/issues/40)) ([eb0713d](https://github.com/anthropics/ClaudeForFoundationModels/commit/eb0713d516e0e00cafb856f1f66b730d6768abae))

## [0.2.2](https://github.com/anthropics/ClaudeForFoundationModels/compare/0.2.1...0.2.2) (2026-09-28)


### Features

* **models:** add claude-sonnet-5-5 ([231d420](https://github.com/anthropics/ClaudeForFoundationModels/commit/231d4203c2a71594dc7566bb8110a7e2f31ca554))

## [0.2.1](https://github.com/anthropics/ClaudeForFoundationModels/compare/0.2.0...0.2.1) (2026-09-22)


### Features

* add claude-opus-5-5 ([#36](https://github.com/anthropics/ClaudeForFoundationModels/issues/36)) ([d34120a](https://github.com/anthropics/ClaudeForFoundationModels/commit/d34120a0d9a3e025c647f0db43455f5d9faf936e))

## [0.2.0](https://github.com/anthropics/ClaudeForFoundationModels/compare/0.1.4...0.2.0) (2026-09-09)


### ⚠ BREAKING CHANGES

* adopt Xcode 27 beta 5 and replay assistant turns as the API sent them ([#24](https://github.com/anthropics/ClaudeForFoundationModels/issues/24))

### Features

* add claude-fable-5 and claude-fable-5-1 ([#35](https://github.com/anthropics/ClaudeForFoundationModels/issues/35)) ([91a3e04](https://github.com/anthropics/ClaudeForFoundationModels/commit/91a3e042a1dafeb7c1457f24672e3638fc9c8bd0))
* add server-side fallbacks ([#32](https://github.com/anthropics/ClaudeForFoundationModels/issues/32)) ([9eae924](https://github.com/anthropics/ClaudeForFoundationModels/commit/9eae92421a43c4e6e20276d942a4e019379b3cd5))
* adopt Xcode 27 beta 5 and replay assistant turns as the API sent them ([#24](https://github.com/anthropics/ClaudeForFoundationModels/issues/24)) ([bd45913](https://github.com/anthropics/ClaudeForFoundationModels/commit/bd4591338e0c3f4798ea38be57ce77ab6934ffb3)), closes [#23](https://github.com/anthropics/ClaudeForFoundationModels/issues/23)
* attribute requests to a user profile ([#33](https://github.com/anthropics/ClaudeForFoundationModels/issues/33)) ([ae91954](https://github.com/anthropics/ClaudeForFoundationModels/commit/ae9195475ad96d9d7f5455a918aea66fdb2dbb14))


### Bug Fixes

* keep the system prompt identical across plain and guided turns ([#29](https://github.com/anthropics/ClaudeForFoundationModels/issues/29)) ([5fa5a8b](https://github.com/anthropics/ClaudeForFoundationModels/commit/5fa5a8ba8050223613cd28dfdada117fb37584ee))
* refuse redirects that leave the configured base URL's authority ([#25](https://github.com/anthropics/ClaudeForFoundationModels/issues/25)) ([fd965bf](https://github.com/anthropics/ClaudeForFoundationModels/commit/fd965bfb9f2d871e4345ecd65557d01f51588ccf))

## [0.1.4](https://github.com/anthropics/ClaudeForFoundationModels/compare/0.1.3...0.1.4) (2026-07-24)


### Features

* add claude-opus-5 ([#21](https://github.com/anthropics/ClaudeForFoundationModels/issues/21)) ([cfad801](https://github.com/anthropics/ClaudeForFoundationModels/commit/cfad8014a79e054c3b9105816c298b143acbc384))
